# Dev Container Features

This repository contains [Dev Container Features](https://containers.dev/implementors/features/), including one that installs the Claude Code CLI.

## Contents

- `src/claude-code`: The Claude Code CLI feature
- `test`: Automated tests for the feature

## Usage

To use the Claude Code feature in your dev container, add it to the `features` object in your `devcontainer.json` file:

```json
{
    "features": {
        "ghcr.io/anthropics/devcontainer-features/claude-code:1.0": {}
    }
}
```
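
If your project has no dev container yet, the script below is a minimal sketch of a complete configuration that includes the feature. The `.devcontainer/` location is the conventional one; the container name and the base image are assumptions chosen for illustration, so substitute whatever your project needs.

```bash
#!/usr/bin/env bash
set -euo pipefail

config=".devcontainer/devcontainer.json"

if [ -e "$config" ]; then
    # Leave an existing configuration untouched.
    echo "$config already exists; add the feature to it by hand"
else
    mkdir -p .devcontainer
    # Assumptions: the "name" and "image" values are placeholders.
    cat > "$config" <<'EOF'
{
    "name": "example-project",
    "image": "mcr.microsoft.com/devcontainers/base:ubuntu",
    "features": {
        "ghcr.io/anthropics/devcontainer-features/claude-code:1.0": {}
    }
}
EOF
    echo "wrote $config"
fi
```

With the dev container CLI and Docker available, `devcontainer up --workspace-folder .` should then build and start the container. Assuming the CLI is installed under the command name `claude`, `devcontainer exec --workspace-folder . claude --version` is a quick way to check the installation.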

## Requirements

The feature depends on Node.js and installs it automatically if it is not already present.

## Building and Testing

You can build and test the feature using the [dev container CLI](https://github.com/devcontainers/cli):

```bash
# Test the feature
devcontainer features test -f claude-code .

# Publish the feature
devcontainer feature publish -n anthropics/devcontainer-features .
```
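
To avoid publishing a feature whose tests fail, the two commands can be chained. Here is a minimal sketch, assuming the CLI is installed (for example with `npm install -g @devcontainers/cli`), Docker is running, and you have push access to the target namespace. The `test_and_publish` function is a hypothetical helper and is not part of this repository.

```bash
# Hypothetical helper: publish only when the feature tests pass.
# Assumption: called from the repository root, which holds src/ and test/.
test_and_publish() {
    # Default to this repository's namespace; pass your own for a fork.
    local namespace="${1:-anthropics/devcontainer-features}"

    if ! devcontainer features test -f claude-code .; then
        echo "tests failed; not publishing" >&2
        return 1
    fi

    devcontainer feature publish -n "$namespace" .
}
```

For a fork, call it with your own namespace, for example `test_and_publish my-org/devcontainer-features` (where `my-org` is a placeholder).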

## License

This project is licensed under the MIT License. See the `LICENSE` file for details.